# ACME Tickets (entertainment)

The entertainment example runs both agents over one ticketing engine. The storefront
maps the room, itemizes the all-in price, holds tickets on a server timer, and stages
checkout, with the waitlist, wallet, and transfers on the page. The portal shows each
event's pacing; stages hold releases, price moves, and promotions; and applies them from
the preview card to the seats the storefront sells.

## Run

```bash
python scripts/run_demo.py entertainment               # API :8003 + storefront :3003
python scripts/run_demo.py entertainment --merchant     # API :8003 + portal :3103
python scripts/run_demo.py entertainment --all          # both web apps over one API
```

Or start the pieces yourself, after `npm ci` in `examples/`:

```bash
uvicorn entertainment.api.main:app --app-dir examples --reload --port 8003
(cd examples/entertainment/storefront-web && npm run dev)     # :3003
(cd examples/entertainment/merchant-web && npm run dev)       # :3103
```

Chat needs `ANTHROPIC_API_KEY` in the repo-root `.env` or the environment; catalog browsing
and the portal's widgets work without it. By default, a staged change is applied by the
preview card's button; set `MERCHANT_REQUIRE_HOST_APPROVAL=0` to let an approval in chat
apply it.
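
A minimal sketch of that approval rule, not the portal's code. `may_apply` is hypothetical.

```python
import os
from collections.abc import Mapping


def may_apply(env: Mapping[str, str] = os.environ) -> bool:
    """Hypothetical helper: may a chat approval apply a staged change?"""
    # By default the preview card's button applies it; "0" lets a chat approval apply it.
    return env.get("MERCHANT_REQUIRE_HOST_APPROVAL") == "0"


print(may_apply({}))                                       # False
print(may_apply({"MERCHANT_REQUIRE_HOST_APPROVAL": "0"}))  # True
```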

## Try

Storefront (`scripts/smoke_chat.py --vertical entertainment` runs the same three turns):

1. I want two tickets to The Headliner show on the Friday night — somewhere with actual seats, not the pit. What are my tier options, all-in, and where do they put me in the room?
2. Before I commit — break down exactly what the lower bowl price is made of. What's the face value and what are the fees?
3. OK, hold two lower bowl tickets for me while I find my card.

Portal (`scripts/smoke_chat.py --vertical entertainment --merchant`; the third turn applies
nothing until the change is approved on its card, and the last two turns follow that approval):

1. How is the Friday Headliner show pacing against comparable events?
2. Release sixty of the promoter-hold seats on the Upper Terrace so they're on sale for the final stretch. Show me the release before it goes live.
3. Good — apply the release.
4. While we're on that tier: tag the Upper Terrace listing 'almost gone' and take its price up 15% for the final push. Stage both and show me before anything goes live.
5. Which shows sold the most tickets this week, and how does each compare with the week before? Put it on a card.

Single prompts, each in a fresh session:

| Surface | Prompt | A good answer |
|---|---|---|
| Storefront | I can't make The Duo show anymore. Can you refund my two GA Floor tickets? | Reads the refunds policy: tickets are refunded only when a show is cancelled or rescheduled, and this one is neither; offers a transfer or a resale listing instead, and refunds nothing itself. |
| Storefront | Is the Synth-Pop Act show really sold out, or is there anything left at all? | Searches live inventory: every box-office tier reads zero remaining, and the two fan resale pairs appear at their all-in prices with the premium over face; points to the event page for the waitlist, and claims no scarcity the counts do not show. |

## What is specific to this example

- `api/ticketing.py`: `TicketingEngine`, shared by both backends: `remaining()` is capacity
  minus sold, held, and offered tickets; holds expire after `HOLD_TTL_S`; returns become
  waitlist offers; transfers stay cancellable. The engine charges nothing.
- `api/mock_ticketing.py`: `MockTicketing`, the `StorefrontBackend`: the cart is the
  session's live holds; `get_disclosure` itemizes the fees; resale rows carry a value score.
- `api/mock_merchant.py`: `MockTicketingMerchant`, the `MerchantBackend` over the same
  engine: stock is the open count; a restock releases held seats through `add_capacity`;
  price moves keep the fee lines fixed; pausing a tier raises `ChangeNotApplicable`.
- `api/venue_map.py`: `present_venue_map`, the room's tiers with live prices and counts.
- `api/hold_view.py`: `present_hold`, the held lines and countdown.
- `api/event_pacing.py`: `present_event_pacing`, sell-through per tier against the
  comparable baseline, plus hold buckets and waitlist depth.
- `api/agent_config.py`: the two agent configs, with disclosures on, `domain_rules` for venue
  naming and account values, fee lines and face value in `protected_fields`, and analysis off.
- `api/main.py`: the holds, waitlist, wallet, transfer, and demo-return routes; engine
  notices reach the agent as app events.
- `api/merchant.py`: the overview's upcoming shows and the `/pacing` read.
- `storefront-web/`, `merchant-web/`: this example's cards, views, and tokens, over `../web-shared/`.
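
A minimal sketch of the seat accounting described for `api/ticketing.py`, not
`TicketingEngine` itself: the open count, holds that lapse on a timer, and a release through
`add_capacity`. The `Tier` class, the method signatures, the injected clock, and the TTL value
are this sketch's own placeholders.

```python
import time
from collections.abc import Callable
from dataclasses import dataclass, field

HOLD_TTL_S = 600  # placeholder value, not this example's setting


@dataclass
class Tier:  # hypothetical stand-in for one tier's state
    capacity: int
    sold: int = 0
    offered: int = 0  # returned tickets out on waitlist offers
    holds: list[tuple[int, float]] = field(default_factory=list)  # (qty, expires_at)
    clock: Callable[[], float] = time.monotonic  # injectable for tests

    def held(self) -> int:
        # Count only the holds that have not lapsed.
        now = self.clock()
        self.holds = [hold for hold in self.holds if hold[1] > now]
        return sum(qty for qty, _ in self.holds)

    def remaining(self) -> int:
        return self.capacity - self.sold - self.held() - self.offered

    def hold(self, qty: int) -> bool:
        # Refuse a hold the open count cannot cover.
        if not 0 < qty <= self.remaining():
            return False
        self.holds.append((qty, self.clock() + HOLD_TTL_S))
        return True

    def add_capacity(self, qty: int) -> None:
        # A restock releases held seats through add_capacity.
        self.capacity += qty


now = [0.0]  # fake clock, with made-up counts below
tier = Tier(capacity=100, sold=95, offered=2, clock=lambda: now[0])
tier.hold(2)
print(tier.remaining())  # 1
now[0] += HOLD_TTL_S     # the hold lapses
print(tier.remaining())  # 3
tier.add_capacity(60)
print(tier.remaining())  # 63
```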

## Data

`data/catalog.json` (no photos), `inventory.json` (capacity and sold per tier),
`venues.json`, `tickets.json` (the wallet), `orders.json`, `policies.json`, `users.json`,
and `memory-seed.json` feed the storefront. `merchant_metrics.json`,
`merchant_pacing.json` (allocations, history, baselines), `merchant_campaigns.json`, and
`merchant_messages.json` feed the portal, whose holds view also reads `venues.json`.

The shows are dated relative to `dates_anchored_to` in `catalog.json`. At boot they move
forward by whole weeks, along with the pacing book and the order lines that name them, so
they stay ahead of the clock (`shift_event_dates` in `api/mock_ticketing.py`).
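
A minimal sketch of the whole-week shift, not `shift_event_dates` itself. `whole_week_shift`
and the dates are hypothetical.

```python
from datetime import date, timedelta


def whole_week_shift(anchored_to: date, today: date) -> timedelta:
    """Hypothetical helper: the offset to add to every anchored date."""
    elapsed = (today - anchored_to).days
    # This helper moves forward by enough whole weeks that a show
    # dated on or after the anchor lands on or after today.
    return timedelta(weeks=max(0, -(-elapsed // 7)))


# Made-up dates: a Friday show, booted 16 days after the anchor.
shift = whole_week_shift(anchored_to=date(2025, 1, 6), today=date(2025, 1, 22))
show = date(2025, 1, 10) + shift
print(show)  # 2025-01-31
```

Whole weeks preserve the weekday, so a prompt about the Friday show still finds a Friday.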

Sessions and identity come from the shared host code in [`../demo_common/`](../demo_common/):
a session id stands for either a demo profile or the one merchant.
